---
title: Claude Opus 4.7
url: https://platform.claude.com/docs/en/models/opus-4-7/overview
description: "Claude Opus 4.7 reference: lifecycle status, model IDs on every platform, context window, output limits, pricing, and migration resources. Claude Opus 4.7 is a legacy model; Claude Opus 5.6 is the current Opus model."
---

**Legacy.** Released April 16, 2026.

Claude Opus 4.7 is still available, but consider migrating to Claude Opus 5.6, the current Opus model. [See Claude Opus 5.6](https://platform.claude.com/docs/en/models/opus-5-6/overview) · [Migrate to Claude Opus 5.6](https://platform.claude.com/docs/en/models/opus-5-6/migration-guide#migrating-from-claude-opus-47)

Model ID: `claude-opus-4-7`

Context window: 1M tokens · Max output: 128K tokens · Input pricing: $5 / MTok · Output pricing: $25 / MTok

[Announcement](https://www.anthropic.com/news/claude-opus-4-7)

## How it compares to the current lineup

| Model | Context | Max output | Price / MTok | Thinking | Default effort | Knowledge cutoff |
| :---- | :---- | :---- | :---- | :---- | :---- | :---- |
| [Claude Fable 5.2](https://platform.claude.com/docs/en/models/fable-5-2/overview) | 1M | 128K | $8 / $40 | Adaptive (always on) | `high` | Jun 2026 |
| [Claude Opus 5.6](https://platform.claude.com/docs/en/models/opus-5-6/overview) | 1M | 128K | $4 / $20 | Adaptive (always on) | `medium` | Oct 2026 |
| **Claude Opus 4.7** (this model) | 1M | 128K | $5 / $25 | Adaptive | `high` | Jan 2026 |
| [Claude Sonnet 5.6](https://platform.claude.com/docs/en/models/sonnet-5-6/overview) | 1M | 128K | $2 / $10 | Adaptive (always on) | `medium` | Oct 2026 |
| [Claude Haiku 5.5](https://platform.claude.com/docs/en/models/haiku-5-5/overview) | 1M | 128K | From $0.10 / $0.50 | Adaptive | `medium` | Jun 2026 |

* **Context:** 1M tokens is roughly 555K words or 2.5M Unicode characters on the current tokenizer (introduced with Claude Opus 4.7). Earlier models fit about 750K words in 1M tokens, or roughly 150K words in 200K tokens.
* **Max output:** Synchronous Messages API limit. On the Message Batches API, Claude Opus 5.5, Claude Opus 5, Claude Sonnet 5.5, Claude Sonnet 5, Claude Haiku 5.5, Claude Opus 4.8, Claude Opus 4.7, Claude Opus 4.6, and Claude Sonnet 4.6 support up to 300K output tokens with the `output-300k-2026-03-24` beta header.
* **Price / MTok:** Base input / output price per million tokens. Batch API requests are 50% off. Prompt cache reads cost 10% of the base input price (2.5% on Claude Fable 5.2, Claude Mythos 5.2, Claude Fable 5.1, and Claude Mythos 5.1; 5% on Claude Opus 5.6, Claude Opus 5.5, Claude Sonnet 5.6, and Claude Sonnet 5.5). See [Pricing](https://platform.claude.com/docs/en/about-claude/pricing) for the full list.
* **Thinking:** Adaptive thinking lets the model decide how much to think, steered by effort. Extended thinking is the manual `budget_tokens` mode on earlier models.
* **Default effort:** The default value of the `effort` parameter on the Claude API. Models without a listed value don’t support the parameter.
* **Knowledge cutoff:** The reliable knowledge cutoff, meaning the date through which the model’s knowledge is most extensive and reliable.
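
The word-to-token ratios in the Context note can be turned into a rough check of whether a document fits. This is a minimal sketch, assuming 1M means 1,000,000 tokens and that your text tokenizes like the averages above. The function names and the `"current"` / `"earlier"` labels are hypothetical.

```python
import math

# Approximate words per 1M tokens, from the Context note.
# The "current" and "earlier" labels are hypothetical names.
WORDS_PER_MTOK = {"current": 555_000, "earlier": 750_000}

# Assumption: a "1M" context window means 1,000,000 tokens.
CONTEXT_TOKENS = 1_000_000


def estimate_tokens(words: int, tokenizer: str = "current") -> int:
    """Hypothetical helper: rough token count for a given word count."""
    return math.ceil(words * 1_000_000 / WORDS_PER_MTOK[tokenizer])


def fits_in_context(words: int, tokenizer: str = "current") -> bool:
    """Hypothetical helper: True if the estimate is within the window."""
    return estimate_tokens(words, tokenizer) <= CONTEXT_TOKENS


print(estimate_tokens(600_000, "earlier"))  # 800000
print(estimate_tokens(600_000, "current"))  # 1081082
```

Under these ratios, a 600K-word corpus fits in 1M tokens on an earlier tokenizer but not on the current one. Actual counts vary with the text, so treat the result as a first estimate only.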

## Specifications

### Model IDs

| Platform | Model ID |
| :---- | :---- |
| Claude API | `claude-opus-4-7` |
| [Amazon Bedrock](https://platform.claude.com/docs/en/build-with-claude/claude-in-amazon-bedrock) | `anthropic.claude-opus-4-7` |
| [Amazon Bedrock (bedrock-runtime)](https://platform.claude.com/docs/en/build-with-claude/claude-on-amazon-bedrock-legacy) | `global.anthropic.claude-opus-4-7` |
| [Claude Models on Google Cloud (Google managed)](https://platform.claude.com/docs/en/build-with-claude/claude-models-on-google-cloud/google-managed) | `claude-opus-4-7` |
| [Microsoft Foundry](https://platform.claude.com/docs/en/build-with-claude/claude-in-microsoft-foundry) | `claude-opus-4-7` |
| [Claude Platform on AWS](https://platform.claude.com/docs/en/build-with-claude/claude-platform-on-aws) | `claude-opus-4-7` |
| [Claude Models on Google Cloud (Anthropic managed)](https://platform.claude.com/docs/en/build-with-claude/claude-models-on-google-cloud/anthropic-managed) | `claude-opus-4-7` |
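
Because the two Amazon Bedrock IDs carry prefixes, code that targets several platforms may benefit from keeping the IDs in one place. The sketch below copies the IDs from the table. The platform keys and the `model_id` helper are hypothetical names, not part of any SDK.

```python
# Model IDs come from the table; the dictionary keys are hypothetical labels.
MODEL_IDS = {
    "claude_api": "claude-opus-4-7",
    "bedrock": "anthropic.claude-opus-4-7",
    "bedrock_runtime": "global.anthropic.claude-opus-4-7",
    "google_cloud_google_managed": "claude-opus-4-7",
    "microsoft_foundry": "claude-opus-4-7",
    "claude_platform_on_aws": "claude-opus-4-7",
    "google_cloud_anthropic_managed": "claude-opus-4-7",
}


def model_id(platform: str) -> str:
    """Hypothetical helper: return the ID, or fail on an unknown platform."""
    try:
        return MODEL_IDS[platform]
    except KeyError:
        raise ValueError(f"Unknown platform: {platform!r}") from None


print(model_id("bedrock_runtime"))  # global.anthropic.claude-opus-4-7
```

Raising on an unknown key avoids silently sending the unprefixed ID to a platform that expects a prefixed one.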

### Pricing

| Feature | Value |
| :---- | :---- |
| Input | $5 / MTok |
| Output | $25 / MTok |
| [5m cache write](https://platform.claude.com/docs/en/build-with-claude/prompt-caching) | $6.25 / MTok |
| [1h cache write](https://platform.claude.com/docs/en/build-with-claude/prompt-caching) | $10 / MTok |
| [Cache read](https://platform.claude.com/docs/en/build-with-claude/prompt-caching) | $0.50 / MTok |
| [Batch API](https://platform.claude.com/docs/en/build-with-claude/batch-processing) | 50% discount on input and output |

[Full price list](https://platform.claude.com/docs/en/about-claude/pricing)
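
These rates can be combined into a per-request cost estimate. The following is a minimal sketch: the rates come from the table, while the category keys and `estimate_cost` are hypothetical. The table lists the batch discount for input and output only, so the sketch doesn't model batch requests that also use caching.

```python
from decimal import Decimal

# USD per million tokens, from the pricing table. Keys are hypothetical labels.
RATES = {
    "input": Decimal("5"),
    "output": Decimal("25"),
    "cache_write_5m": Decimal("6.25"),
    "cache_write_1h": Decimal("10"),
    "cache_read": Decimal("0.50"),
}
BATCH_MULTIPLIER = Decimal("0.5")  # 50% discount on input and output


def estimate_cost(tokens: dict[str, int], batch: bool = False) -> Decimal:
    """Hypothetical helper: estimated USD cost for token counts by category."""
    if batch and set(tokens) - {"input", "output"}:
        # Batch plus caching is left unmodeled in this sketch.
        raise ValueError("Batch pricing is modeled for input and output only")
    total = sum((RATES[k] * n for k, n in tokens.items()), Decimal(0)) / 1_000_000
    return total * BATCH_MULTIPLIER if batch else total


usage = {"input": 100_000, "output": 10_000}
print(f"${estimate_cost(usage):.3f}")              # $0.750
print(f"${estimate_cost(usage, batch=True):.3f}")  # $0.375
```

At these rates, each cache read saves $4.50 / MTok relative to base input. A 5m write costs $1.25 / MTok more than base input, so one read covers it; a 1h write costs $5 / MTok more, so it takes two reads.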

### Capabilities

| Feature | Value |
| :---- | :---- |
| [Context window](https://platform.claude.com/docs/en/build-with-claude/context-windows) | 1M tokens |
| Max output | 128K tokens |
| [Max output (Batch API, beta)](https://platform.claude.com/docs/en/build-with-claude/batch-processing#extended-output-beta) | 300K tokens |
| [Thinking](https://platform.claude.com/docs/en/build-with-claude/thinking) | Adaptive |
| [Default effort](https://platform.claude.com/docs/en/build-with-claude/effort) | `high` |
| Input → output | Text and images → text |
| Reliable knowledge cutoff | Jan 2026 |
| Training data cutoff | Jan 2026 |
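
The output limits and defaults above can be checked before a request is sent. This sketch assumes 128K and 300K mean 128,000 and 300,000 tokens, that the beta value is sent in the `anthropic-beta` header, and that the `thinking` and `output_config` fields take the shapes shown; confirm those against the linked thinking and effort pages. `build_request` is a hypothetical helper and makes no network call.

```python
SYNC_MAX_OUTPUT = 128_000   # assumption: 128K means 128,000
BATCH_MAX_OUTPUT = 300_000  # assumption: 300K means 300,000
EXTENDED_OUTPUT_BETA = "output-300k-2026-03-24"


def build_request(prompt: str, max_tokens: int, batch: bool = False) -> tuple[dict, dict]:
    """Hypothetical helper: return (extra_headers, message_params)."""
    limit = BATCH_MAX_OUTPUT if batch else SYNC_MAX_OUTPUT
    if not 0 < max_tokens <= limit:
        raise ValueError(f"max_tokens must be between 1 and {limit}")

    headers = {}
    if max_tokens > SYNC_MAX_OUTPUT:
        # Only reachable for batch requests. Header name is an assumption.
        headers["anthropic-beta"] = EXTENDED_OUTPUT_BETA

    params = {
        "model": "claude-opus-4-7",
        "max_tokens": max_tokens,
        "thinking": {"type": "adaptive"},     # assumed field shape
        "output_config": {"effort": "high"},  # assumed field shape; matches the default
        "messages": [{"role": "user", "content": prompt}],
    }
    return headers, params


headers, params = build_request("Summarize this report.", 200_000, batch=True)
print(headers)  # {'anthropic-beta': 'output-300k-2026-03-24'}
```

The beta header is added only when the requested output exceeds the synchronous limit, so smaller requests don't depend on a beta feature.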

### Availability

| Feature | Value |
| :---- | :---- |
| [Status](https://platform.claude.com/docs/en/about-claude/model-deprecations) | Active (legacy) |
| Released | April 16, 2026 |
| Retirement | Not sooner than April 16, 2027 |
| Platforms | Claude API, [Amazon Bedrock](https://platform.claude.com/docs/en/build-with-claude/claude-in-amazon-bedrock), [Amazon Bedrock (bedrock-runtime)](https://platform.claude.com/docs/en/build-with-claude/claude-on-amazon-bedrock-legacy), [Claude Models on Google Cloud (Google managed)](https://platform.claude.com/docs/en/build-with-claude/claude-models-on-google-cloud/google-managed), [Microsoft Foundry](https://platform.claude.com/docs/en/build-with-claude/claude-in-microsoft-foundry), [Claude Platform on AWS](https://platform.claude.com/docs/en/build-with-claude/claude-platform-on-aws), [Claude Models on Google Cloud (Anthropic managed)](https://platform.claude.com/docs/en/build-with-claude/claude-models-on-google-cloud/anthropic-managed) |
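
The retirement date is a lower bound rather than a scheduled shutdown, which can still be useful for planning a migration. As a minimal sketch, the helper below warns as that date approaches. The function names and the 90-day threshold are hypothetical choices.

```python
from datetime import date

# "Not sooner than" date from the availability table; actual retirement may be later.
EARLIEST_RETIREMENT = date(2027, 4, 16)


def days_of_guaranteed_availability(today: date) -> int:
    """Hypothetical helper: days left before the earliest possible retirement."""
    return max((EARLIEST_RETIREMENT - today).days, 0)


def should_plan_migration(today: date, lead_days: int = 90) -> bool:
    """Hypothetical helper: the 90-day default is an arbitrary assumption."""
    return days_of_guaranteed_availability(today) <= lead_days


print(days_of_guaranteed_availability(date(2026, 4, 16)))  # 365
```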

## Resources

<CardGroup cols={3}>
  <Card title="Migrate to Claude Opus 5.6" icon="arrows-left-right" href="https://platform.claude.com/docs/en/models/opus-5-6/migration-guide#migrating-from-claude-opus-47">
    What changes when moving from Claude Opus 4.7 to Claude Opus 5.6.
  </Card>

  <Card title="Claude Opus 5.6" icon="arrow-right" href="https://platform.claude.com/docs/en/models/opus-5-6/overview">
    The current Opus model: overview, specs, and resources.
  </Card>
</CardGroup>

## Reference

<CardGroup cols={3}>
  <Card title="System prompt" icon="text" href="https://platform.claude.com/docs/en/release-notes/system-prompts/overview#claude-opus-4-7">
    The system prompt Claude Opus 4.7 uses on claude.ai and the Claude apps.
  </Card>

  <Card title="System card" icon="file" href="https://www.anthropic.com/claude-opus-4-7-system-card">
    Safety evaluations and deployment decisions for Claude Opus 4.7.
  </Card>

  <Card title="Pricing" icon="coins" href="https://platform.claude.com/docs/en/about-claude/pricing">
    Full price list, including batch discounts and prompt caching rates.
  </Card>

  <Card title="Model IDs and versioning" icon="fingerprint" href="https://platform.claude.com/docs/en/about-claude/models/model-ids-and-versions">
    How model IDs, aliases, and pinned snapshots work.
  </Card>

  <Card title="Model deprecations" icon="clock" href="https://platform.claude.com/docs/en/about-claude/model-deprecations">
    Lifecycle status and retirement commitments for every Claude model.
  </Card>
</CardGroup>